# Life Sciences Marketplace for Claude Code

This marketplace provides skills for life sciences research. Skills are domain-specific workflows that extend Claude's expertise.

## Quick Start

```bash
# These are slash commands: enter them in a Claude Code session, not a shell

# Add the marketplace
/plugin marketplace add anthropics/life-sciences

# Install skills
/plugin install clinical-trial-protocol@life-sciences
/plugin install scientific-problem-selection@life-sciences
/plugin install binder-gauntlet@life-sciences
```

## Available Skills

### Clinical Trial Protocol
**Plugin ID**: `clinical-trial-protocol@life-sciences`

Generate FDA/NIH-compliant clinical trial protocols for medical devices or drugs.

### Scientific Problem Selection
**Plugin ID**: `scientific-problem-selection@life-sciences`

A systematic framework for choosing scientific problems and making strategic research decisions. Based on Fischbach & Walsh's methodology in Cell (2024), this skill helps researchers generate project ideas, assess risk, troubleshoot stuck projects, and plan their research.

**Use cases:**
- Pitch and refine new research ideas
- Evaluate project risks and feasibility
- Navigate decision trees in active projects
- Plan research strategy and choose problems

### Clinical Trial Forecast
**Plugin ID**: `clinical-trial-forecast@life-sciences`

Estimate the probability that a registered clinical trial meets its goal, with a cited report and the simulation model behind the number. Runs in Claude Science; see the [skill's README](clinical-trial-forecast/README.md).
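As a rough illustration of how a simulation can yield such a probability, here is a minimal Monte Carlo sketch. It is not the skill's model. It assumes a two-arm trial, a continuous endpoint with standard deviation 1, a normal prior on the true effect, and success defined as z > 1.96. The function name `success_probability` and all input values are hypothetical.

```bash
# Hypothetical helper (not part of the skill).
# Usage: success_probability PRIOR_MEAN PRIOR_SD N_PER_ARM [SIMULATIONS]
success_probability() {
  awk -v mu="$1" -v tau="$2" -v n="$3" -v sims="${4:-20000}" '
    # Standard normal draw via the Box-Muller transform
    function randn() { return sqrt(-2 * log(1 - rand())) * cos(2 * pi * rand()) }
    BEGIN {
      srand(1)
      pi = atan2(0, -1)
      se = sqrt(2 / n)                    # assumes outcome SD of 1 in both arms
      for (i = 0; i < sims; i++) {
        effect   = mu + tau * randn()     # true effect drawn from the assumed prior
        estimate = effect + se * randn()  # effect observed in one simulated trial
        if (estimate / se > 1.96) wins++  # assumed success criterion
      }
      printf "%.2f\n", wins / sims        # fraction of simulated trials that succeed
    }'
}

# Illustrative inputs only: prior mean 0.3, prior SD 0.15, 200 patients per arm
success_probability 0.3 0.15 200
```

Because each simulated trial draws a new true effect, the result reflects uncertainty about the effect itself as well as sampling noise, unlike a power calculation at one fixed effect size.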

### Binder Gauntlet
**Plugin ID**: `binder-gauntlet@life-sciences`

Validate de novo designed protein binders with independent re-prediction and controls, profile their developability, and write a dossier that states what was not checked. All results are computational predictions.

## Removed Plugins

This repository has been refocused on skills, so it no longer carries MCP connector plugins. If you installed one, it will no longer update from this marketplace. Earlier versions remain available in the git history.

The following skills were also removed: `instrument-data-to-allotrope`, `nextflow-development`, `scvi-tools`, and `single-cell-rna-qc`.
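One way to recover a removed plugin or skill from the git history is sketched here. It needs a full (non-shallow) clone of this repository and the path of the removed item. The helper name `restore_removed` is hypothetical.

```bash
# Hypothetical helper: restore a deleted path from the last commit that still had it.
restore_removed() {
  local target="$1"
  local deleted_in

  # Most recent commit that deleted a file under the given path
  deleted_in=$(git log -n 1 --diff-filter=D --format=%H -- "$target")
  if [ -z "$deleted_in" ]; then
    echo "no deletion of $target found in history" >&2
    return 1
  fi

  # The parent of that commit still contains the files it deleted; this restores and stages them
  git checkout "${deleted_in}^" -- "$target"
}
```

From the repository root, `restore_removed <path>` would bring that path back into the working tree as it stood just before that commit. The restored copy is a snapshot and will not receive updates from this marketplace.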
